# Theme examples

Twenty scenes to paint behind your Claude Code desktop window, light and dark.

Pick a scene for a project or for one session: a lagoon seen from above, a night reef, a koi pond, halftone sunrises, pen-plotter tides, paper gardens, a departure board, a starfield in braille dots and more. Each scene is drawn for a dark or for a light window and is animated. Its motion stops when your system asks for reduced motion; see Motion and comfort below.

This plugin is an example of what a plugin can do with the backdrop of the desktop window: read it, copy it, change it. If you have an earlier copy installed under the name `desktop-themes`, turn that one off first: both use the same two command names, and the themes you chose there do not carry over.

## Use

- `/custom-theme` shows a card with every theme, under the kind of window each is made for, with a preview button.
- `/custom-theme list` names all twenty, under the kind of window each is made for.
- `/custom-theme <name>` applies one to this project. Other open sessions of the project that have no choice of their own take it at their next turn. The name can be typed as the list prints it or as its title, in upper or lower case.
- `/custom-theme <name> session` applies it to this session only.
- `/custom-theme off` clears the project's theme. Other open sessions of the project that have no choice of their own clear at their next turn.
- `/custom-theme off session` clears this session alone. The project keeps its theme.
- `/fireworks` sets off a short show over the theme. One also goes off when Claude says "merged". One show runs at a time.
- `/fireworks auto off` turns off the show that goes off on "merged", and `/fireworks auto on` turns it on again. `/fireworks` itself still sets off a show.
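
The `/custom-theme` rules above can be sketched as a small parser plus a rule for which theme a session shows. This is a minimal sketch, not the plugin's own code: the three theme names appear in this README, the function names and the `OFF` marker are the sketch's own, and it matches names only, not titles.

```python
# The names come from this README.
THEMES = [
    "koi-mosaic",
    "dither-dunes",
    "dither-dunes-night",
]
OFF = "off"  # this sketch's marker for a session cleared on its own


def find_theme(text):
    """Match a listed name, ignoring letter case."""
    wanted = text.strip().lower()
    for name in THEMES:
        if wanted == name:
            return name
    return None


def parse(args):
    """Turn the text after /custom-theme into (action, theme, scope)."""
    words = args.split()
    if not words:
        return ("card", None, None)
    if [w.lower() for w in words] == ["list"]:
        return ("list", None, None)
    scope = "project"
    # A trailing "session" narrows the command to this session.
    if len(words) > 1 and words[-1].lower() == "session":
        scope = "session"
        words = words[:-1]
    rest = " ".join(words)
    if rest.lower() == "off":
        return ("clear", None, scope)
    theme = find_theme(rest)
    return ("apply", theme, scope) if theme else ("unknown", None, None)


def theme_for(session_choice, project_theme):
    """A session's own choice wins; without one it follows the project."""
    if session_choice is None:
        return project_theme
    return None if session_choice == OFF else session_choice


print(parse("Koi-Mosaic session"))   # ('apply', 'koi-mosaic', 'session')
print(theme_for(OFF, "koi-mosaic"))  # None
```

In this sketch, clearing one session is stored as a choice of its own, which is why the session stays bare while the project keeps its theme.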

## Light and dark windows

Each theme is made for a light or for a dark window; the card, the list and the reply you get on applying a theme all say which. Eight of the twenty come in both kinds, and each of those names its twin. Whether the window switches to match a theme's kind is up to the app and depends on its version. If the window keeps your own setting, pick a theme made for that setting, or change it under Settings, General, Appearance.

## What it needs

A version of Claude Desktop that draws a mod's backdrop behind the chat. If no window has reported that it draws one, every command still answers, and the reply to applying or previewing a theme, or to typing `/fireworks`, adds that this window may not draw themes yet. A theme applied to the project is saved all the same.
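
A minimal sketch of that behaviour: saving does not depend on what the windows report, and only the reply changes. The function name, its parameters and the exact wording of the reply are assumptions, not the plugin's own.

```python
# Assumed wording, based on the description in this README.
NOTE = "This window may not draw themes yet."


def apply_to_project(saved, project, theme, windows_drawing):
    """Hypothetical helper: save the theme, then build the reply."""
    saved[project] = theme  # saved whether or not any window draws it
    reply = f"Applied {theme} to this project."
    if windows_drawing == 0:  # no window has reported that it draws a backdrop
        reply += " " + NOTE
    return reply
```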

## What it does not do

The plugin looks at what Claude says for one word, "merged", and keeps none of it. At the start of each turn it checks the chosen theme and reads no text of your prompt. To tell which project a session in a git worktree belongs to, it asks Claude Code for the session's folder and repository, and looks from the project folder upward for an entry named `.git`; it opens no file.

It writes a line to Claude Code's debug log saying how it found the project, and another whenever that changes; neither line contains a path, and the log is kept when Claude Code runs with debugging on. If a background step fails, it adds a dim line with the error's own words to the transcript; that line is not sent to Claude. It sends nothing anywhere.
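
The upward search for `.git` can be sketched as follows. This is a minimal sketch, not the plugin's code: the function name and the `exists` parameter are the sketch's own.

```python
import os
from pathlib import Path


def find_git_top(folder, exists=os.path.lexists):
    """Return the nearest folder at or above `folder` that has a .git entry."""
    start = Path(folder)
    for candidate in (start, *start.parents):
        # An existence check looks at the entry without opening it, and accepts
        # both a .git folder and the .git file of a linked worktree.
        if exists(candidate / ".git"):
            return candidate
    return None
```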

It stores the name of the theme you chose, per project, under the project folder's path. For a session in a linked git worktree, that is the path of the matching folder in the repository's main working tree. For a session with a choice of its own, it stores that name under the session's id, and keeps it for the 200 sessions that chose most recently. If you turn off the show that goes off on "merged", it stores that too.

A session's own state also holds its choice, the theme being previewed and two flags for the card; that state lives in memory and ends with the session. To tell sessions apart it reads one environment variable, the desktop app's id for the session, and nothing else from your environment.
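
The limit of 200 sessions behaves like a map ordered by last choice that drops its oldest entry. A minimal in-memory sketch, assuming the hypothetical class and method names below; how the plugin writes these values to disk is left out.

```python
from collections import OrderedDict

MAX_SESSIONS = 200  # the limit stated in this README


class ThemeStore:
    """Hypothetical store for theme names, kept in memory for illustration."""

    def __init__(self):
        self.projects = {}             # project folder path -> theme name
        self.sessions = OrderedDict()  # session id -> theme name, oldest first

    def choose_for_project(self, path, theme):
        self.projects[path] = theme

    def choose_for_session(self, session_id, theme):
        self.sessions[session_id] = theme
        # Choosing again makes this session the most recent one.
        self.sessions.move_to_end(session_id)
        # Drop the sessions whose last choice is oldest.
        while len(self.sessions) > MAX_SESSIONS:
            self.sessions.popitem(last=False)
```

Only choosing moves a session to the end here; reading its theme does not, which matches keeping the sessions that chose last.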

## Motion and comfort

If your system asks for reduced motion, every scene rests in a composed picture and the bursts of a fireworks show stay hidden, on purpose. With no theme set, a show still lays its own night sky over the window for its few seconds. When the app draws without GPU acceleration, it stops a scene's motion. Whether the app's own Motion setting also stops it depends on the version of the app; the mod reads none of the app's settings.
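
These cases can be summarised as two small rules. This is a sketch of the described outcome, not of how the scenes are drawn: the function names and layer labels are assumptions, and the app's own Motion setting is left out because its effect depends on the version.

```python
def scene_moves(reduced_motion, gpu_accelerated):
    """Hypothetical rule: either condition alone stops a scene's motion."""
    return not reduced_motion and gpu_accelerated


def show_layers(theme, reduced_motion):
    """Hypothetical rule: what a fireworks show puts on screen, bottom first."""
    layers = [theme or "night sky"]  # with no theme, the show brings its own sky
    if not reduced_motion:
        layers.append("bursts")      # hidden under reduced motion
    return layers


print(show_layers(None, reduced_motion=True))  # ['night sky']
```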

## Known limits

Parts of a scene's artwork lie under the chat text, the sidebar and the session rail. How each scene looks beside them has not been measured.

In a new session and after `/clear`, no theme shows until you send a message. In a reopened archived session, none shows at first.

The check for whether a theme will show is made at the moment the theme is set, and for the session as a whole, not for each window on it. A window that connects afterwards can still draw the theme, and so can a window that has not told Claude Code that it draws themes.

With another backdrop mod installed, a fireworks show or a preview ends on a bare window until that mod sets its backdrop again. A session has one theme at a time, so on newer versions of Claude Code clearing a theme clears whichever one is set, even if another plugin set it.

A session that runs elsewhere, such as over SSH or in WSL, shares no saved theme with the sessions on this machine.

A session in a linked git worktree takes the theme of its project, and a theme applied or cleared there is the project's. Where the project is a folder below the top of its repository and the session starts at the top of the worktree, the session takes the theme of the repository's top folder, and a theme applied there is saved for that top folder.
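
One way to picture this mapping: take the session's folder relative to the top of the worktree and attach it to the top of the main working tree. A minimal sketch with hypothetical paths and a hypothetical function name, not the plugin's own code.

```python
from pathlib import PurePosixPath


def matching_folder(folder, worktree_top, main_top):
    """Hypothetical helper: map a worktree folder to the main working tree."""
    relative = PurePosixPath(folder).relative_to(worktree_top)
    return str(PurePosixPath(main_top) / relative)


# Assumed layout: the project is /src/repo/apps/web, the worktree is /src/wt.
# A session in the matching subfolder finds the project's own theme.
print(matching_folder("/src/wt/apps/web", "/src/wt", "/src/repo"))  # /src/repo/apps/web
# A session at the top of the worktree maps to the repository's top folder.
print(matching_folder("/src/wt", "/src/wt", "/src/repo"))           # /src/repo
```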

A session started inside a submodule keeps a theme of its own folder. A theme that an earlier version saved under a worktree's own path is not read.

A session works out which project it belongs to when it first needs to, and in most cases keeps the answer until the plugin reloads. If a file system error interrupts that lookup, the session can keep to its own folder's theme until the reload. In a worktree session whose working folder has moved away from the project folder, a theme applied to the project can be saved under the worktree's own path, where it is not found once the two folders are the same again.

On a disk that ignores upper and lower case, a project opened under another capitalisation of its path may not show its theme.

When the app stops a scene's motion for a reason other than your system's setting, three scenes (`koi-mosaic`, `dither-dunes` and `dither-dunes-night`) keep some details in view that their resting picture hides.

With the keyboard alone, Escape does not close the `/custom-theme` card. Its close button does, and so does choosing a theme on it; closing it does not return focus to the prompt field.

## License

Apache License 2.0. The full text is in the LICENSE file beside this one.
